# html-plan

Get a plan you can read in a minute and answer in place.

```
/html-plan add send later to the composer
```

The command produces one HTML page. The plan on it is a tree of claims:

| Level | Answers | Shown as |
|---|---|---|
| Title | What is this? | a short name, with your own words under “Why” |
| 1 | What can someone now do or see? | a UI mockup or a state machine |
| 2 | How does that work? | a call stack, a schema or a snippet |
| 3 | Where? | the code |
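
One way to picture the levels is as nested data. This is a minimal sketch, not the skill's real format: the field names (`title`, `why`, `claims`, `level`, `text`, `children`), the `outline` helper and the sample text are all assumptions made for illustration.

```javascript
// Hypothetical plan shape and sample text; not the skill's actual format.
const plan = {
  title: "Send later",
  why: "add send later to the composer",
  claims: [
    {
      level: 1, // what someone can now do or see
      text: "A user can pick a send time",
      children: [
        {
          level: 2, // how that works
          text: "The draft is saved with a send time",
          children: [
            { level: 3, text: "The save handler", children: [] }, // where
          ],
        },
      ],
    },
  ],
};

// Hypothetical helper: the title plus every claim down to `depth`,
// indented two spaces per level.
function outline(plan, depth) {
  const lines = [plan.title];
  const walk = (claim) => {
    if (claim.level > depth) return; // deeper claims stay hidden
    lines.push("  ".repeat(claim.level) + claim.text);
    claim.children.forEach((child) => walk(child));
  };
  plan.claims.forEach((claim) => walk(claim));
  return lines;
}

console.log(outline(plan, 1).join("\n"));
```

In this sketch, raising `depth` from 1 to 3 reveals the "how" and then the "where" under each claim.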

Closed, the tree is the summary. Open it one level at a time. Each decision has a number, and a button at the bottom (“3 to answer”) jumps to the next decision you have not opened. Pick options, edit a schema, or comment on any claim or line, then press **Respond** and paste the single combined answer back to Claude.
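
The button and the **Respond** step can be sketched as two small functions. The function names and the fields are this example's own. The text layout of the answer follows the one shown in the skill's `SKILL.md`; schema edits, struck items and the closing note are left out.

```javascript
// Hypothetical state and sample text; not the page's actual data.
const title = "Scheduling Sent Messages in PostBox";
const decisions = [
  { id: 1, claim: "1.3", question: "How many scheduled messages per user?", opened: true, choice: "500", value: "500", was: "50" },
  { id: 2, claim: "3.3", question: "Should a failed send retry on its own?", opened: true, choice: "Yes, 3 times, 5 minutes apart", value: "3" },
  { id: 3, claim: "4.1", question: "Where does the user see scheduled messages?", opened: false, choice: "A new “Scheduled” folder", value: "folder" },
];
const comments = [{ target: "3.2 Cancel wins if it lands before the worker's claim.", text: "what does the user see when it is too late?" }];

// Next decision not yet opened, or undefined if all were opened.
function nextUnopened(decisions) {
  return [...decisions].sort((a, b) => a.id - b.id).find((d) => !d.opened);
}

// Layout: the title, all decisions with their current answer, then the comments.
function buildResponse(title, decisions, comments) {
  const choices = decisions.map((d) => {
    const note = !d.opened
      ? "  _(not opened; default kept)_"
      : d.was === undefined
        ? "  _(kept as proposed)_"
        : "";
    const changed = d.was === undefined ? "" : `  ✎ (was: ${d.was})`;
    return `${d.id}. [${d.claim}] ${d.question}${note}\n   → **${d.choice}** \`${d.value}\`${changed}`;
  });
  const notes = comments.map((c) => `- **${c.target}**\n  > ${c.text}`);
  return [`# Re: ${title}`, "## Decisions", ...choices, "## Comments", ...notes].join("\n");
}

console.log(nextUnopened(decisions).id); // prints 3
console.log(buildResponse(title, decisions, comments));
```

Keeping the decision numbers in the answer lets each choice be matched back to its place in the plan.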

Needs `node` to pack the page into a single file. No other dependencies.
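
Packing usually means inlining linked styles and scripts into the HTML. A minimal sketch of that idea, assuming simple `<link>` and `<script>` tags written exactly as matched here; `pack`, `read` and the file names are hypothetical, and the skill's own packer may work differently.

```javascript
// Hypothetical packer: replaces external CSS and JS tags with inline ones.
// `read` maps a path to its text content.
function pack(html, read) {
  return html
    .replace(
      /<link rel="stylesheet" href="([^"]+)">/g,
      (_, href) => `<style>${read(href)}</style>`
    )
    .replace(/<script src="([^"]+)"><\/script>/g, (_, src) => {
      // Escape "</script" so inlined code cannot close the tag early.
      const code = read(src).replace(/<\/script/gi, "<\\/script");
      return `<script>${code}</script>`;
    });
}

// Hypothetical in-memory files, standing in for files on disk.
const files = {
  "plan.css": "body { margin: 0 }",
  "plan.js": 'console.log("ready")',
};
const page =
  '<link rel="stylesheet" href="plan.css"><script src="plan.js"></script>';

const packed = pack(page, (path) => files[path]);
console.log(packed);
```

For files on disk, `read` could be `(path) => fs.readFileSync(path, "utf8")` using the built-in `node:fs` module, which needs no install.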

See `skills/html-plan/examples/scheduled-send.html` for a full plan.
